# Step 0: Audit

Find every agent, write down what it is, and give each one a verdict. Nothing changes in
the code during this step.

## Find the agents

A subagent, for this purpose, is anything that another agent or a router calls and that
has its own system prompt and its own model loop or context. Look for:

- prompt files and prompt strings, and the code that sends them
- agent classes, graph nodes, handoff or delegate tools, "agents as tools"
- agents exposed to the main agent through MCP
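
A text search is a quick first pass over that list. This is a minimal sketch: the patterns,
file suffixes, skipped folders and function names are all assumptions, so adjust them to
the framework the repo uses.

```python
import re
from pathlib import Path

# Assumption: hypothetical starting patterns, not tied to any one framework.
PATTERNS = {
    "prompt": re.compile(r"system[_ ]?prompt|instructions\s*=", re.IGNORECASE),
    "agent": re.compile(r"class\s+\w*Agent\b|add_node\(|handoff|delegate", re.IGNORECASE),
    "mcp": re.compile(r"mcp", re.IGNORECASE),
}
# Assumption: folders that hold no first-party agent code.
SKIP = {".git", "node_modules"}


def scan_text(text):
    """Yield (line number, kind, line) for each pattern a line matches."""
    for number, line in enumerate(text.splitlines(), start=1):
        for kind, pattern in PATTERNS.items():
            if pattern.search(line):
                yield number, kind, line.strip()


def scan_repo(root, suffixes=(".py", ".ts", ".md", ".yaml")):
    """Yield ("path:line", kind, line) for every match under root."""
    for path in sorted(Path(root).rglob("*")):
        if SKIP.intersection(path.parts):
            continue
        if path.is_file() and path.suffix in suffixes:
            text = path.read_text(encoding="utf-8", errors="ignore")
            for number, kind, line in scan_text(text):
                yield f"{path}:{number}", kind, line
```

Treat the hits as candidates. Read each one to confirm it has its own prompt and its own
loop or context.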

Also find what sits in front of them: the router, orchestrator, intent classifier or
planner. It gets a row too, with the verdict `main`, because it is what becomes the single
loop. Its prompt is usually the longest in the system and holds the rules every team added.

Last, note the glue: the code that decides which agent runs, passes context between
agents, and stitches their answers together. Most of it goes away as subagents fold.

## Fill in the inventory

Copy `templates/inventory.tsv` (in this skill's folder) to `single-loop/inventory.tsv` in
the repo and add one row per agent. Keep each cell on one line and separate items with
semicolons. The inventory is the backing record. The person reads the plan, not this file.

| Column | What to write |
| --- | --- |
| `agent` | Its name in the code |
| `owner` | Team or person, from CODEOWNERS, comments, tags in prompts or git history. Add "(inferred)" when it is a guess. `unknown` is allowed |
| `prompt` | Path, and rough size in tokens (characters divided by four is close enough) |
| `tools` | How many, and their names |
| `invoked_by` | `handoff` (it takes over the conversation), `tool_call` (it returns to the caller), `pipeline` (fixed position in a sequence) or `entry` (the router or main agent) |
| `returns` | `free_text` or `structured` |
| `talks_to_user` | `yes` only if its words reach the user without another agent rewriting them |
| `context_read` | Rough input tokens per call. Use the traces if they record tokens. Otherwise estimate from the size of what its tools return |
| `traffic` | Share of traces it appears in. Write "inferred" if there are no traces |
| `chains_with` | Agents it runs right before or after |
| `evals` | Path of any eval that covers it, with task ids or tags if one file covers several agents |
| `verdict` | One of the verdicts below |
| `evidence` | File and line, or trace numbers, behind the verdict |
| `confidence` | `high`: the code and the traces both show it. `medium`: only one of them does, or traffic is inferred. `low`: a guess the owner has to confirm |
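
A small check can catch rows that drift from this table. The sketch below takes the
column names in the order the file has them. The function names are hypothetical.

```python
import re

ALLOWED = {
    "invoked_by": {"handoff", "tool_call", "pipeline", "entry"},
    "returns": {"free_text", "structured"},
    "confidence": {"high", "medium", "low"},
}
VERDICT = re.compile(r"main|fold|as-tool|keep|merge:\S+")


def rough_tokens(text):
    """Estimate tokens as characters divided by four."""
    return len(text) // 4


def check_row(line, columns):
    """Return a list of problems with one tab-separated inventory row."""
    cells = line.rstrip("\n").split("\t")
    if len(cells) != len(columns):
        return [f"expected {len(columns)} cells, got {len(cells)}"]
    row = dict(zip(columns, cells))
    problems = [
        f"bad {name}: {row[name]!r}"
        for name, allowed in ALLOWED.items()
        if row[name] not in allowed
    ]
    if not VERDICT.fullmatch(row["verdict"]):
        problems.append(f"bad verdict: {row['verdict']!r}")
    if not row["evidence"].strip():
        problems.append("verdict has no evidence")
    return problems
```

A cell that spilled onto a second line shows up as a wrong cell count.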

## Use traces if there are any

First look in the repo for an export of production traces or logs. If there is none, ask
the person whether one can be pulled. The export needs one line per subagent call with a
trace id, a timestamp and the agent name. With one in hand, run the script from this
skill's folder (the one that holds `SKILL.md`):

```bash
python3 <skill folder>/scripts/coupling_map.py traces.jsonl
```

It reports volume, time share, the most common sequences and which pairs run back to
back. Add `--exclude <name>` only if the router itself appears as an agent in the file.
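
To show how such an export maps onto the `traffic` and `chains_with` columns, here is a
rough sketch. It is not the script's own code. The field names (`trace_id`, `timestamp`,
`agent`), the agent names and the sample lines are made up, so check the script for the
fields it expects.

```python
import json
from collections import Counter, defaultdict

# Made-up sample with assumed field names.
SAMPLE = """\
{"trace_id": "t1", "timestamp": "2024-01-01T10:00:00Z", "agent": "orders"}
{"trace_id": "t1", "timestamp": "2024-01-01T10:00:05Z", "agent": "refunds"}
{"trace_id": "t2", "timestamp": "2024-01-01T11:00:00Z", "agent": "orders"}
"""


def summarise(lines, exclude=()):
    """Return (share of traces per agent, count of back-to-back pairs)."""
    traces = defaultdict(list)
    for line in lines:
        if line.strip():
            call = json.loads(line)
            if call["agent"] not in exclude:
                traces[call["trace_id"]].append((call["timestamp"], call["agent"]))

    seen, pairs = Counter(), Counter()
    for calls in traces.values():
        # Timestamps in one ISO 8601 format and time zone sort correctly as strings.
        order = [agent for _, agent in sorted(calls)]
        seen.update(set(order))  # count each agent once per trace
        pairs.update((a, b) for a, b in zip(order, order[1:]) if a != b)
    return {agent: n / len(traces) for agent, n in seen.items()}, pairs


traffic, pairs = summarise(SAMPLE.splitlines())
```

Excluding the router matters when it is logged between calls: otherwise most pairs are
just the router next to some agent, and the real chains are hidden.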

If there are no traces, work out the chains from the code (one agent's output is another's
required input) and mark the traffic columns as inferred.
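
One way to do that by hand is to note what each agent needs and what it produces, then
match them up. In this sketch the agent names, the data names and `infer_chains` are all
hypothetical.

```python
# Hypothetical notes taken while reading each agent's inputs and outputs.
AGENTS = {
    "orders": {"needs": {"customer_id"}, "produces": {"order"}},
    "refunds": {"needs": {"order"}, "produces": {"refund"}},
    "faq": {"needs": {"question"}, "produces": {"answer"}},
}


def infer_chains(agents):
    """Return (first, second) pairs where first produces something second needs."""
    return sorted(
        (first, second)
        for first in agents
        for second in agents
        if first != second and agents[first]["produces"] & agents[second]["needs"]
    )
```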

## Give each agent a verdict

| Verdict | Use it when |
| --- | --- |
| `main` | The router or orchestrator. It becomes the single loop. |
| `fold` | The default. The subagent is a prompt (procedure, domain knowledge) plus some API calls, and nothing about its work needs a separate context. It becomes a skill, tools, or both, in the main agent. |
| `merge:<other>` | Two subagents chain on each other's output, read the same data, or run together in most traces. Both rows get this verdict, each naming the other. |
| `as-tool` | It should keep its own context, and its job fits one bounded call. The main agent calls it like any other tool, gets a structured result, and keeps the conversation. |
| `keep` | It has to hold the conversation with the user itself, or it belongs to another company and cannot be changed. The full handoff stays. This is rare. |

**When a subagent has earned its own context.** One of these has to be true. Check each
one and write the number or the line that shows it.

1. **Context.** It reads far more than the main agent needs afterwards: logs, long
   documents, big search results. As a rough guide, tens of thousands of tokens per call
   qualifies, and a few thousand does not. Before you settle on this, ask whether the tool
   could simply return less (filter, search, paginate). If it could, the better plan is
   often `fold` with a better tool. Put that to the owner as an open question.
2. **Parallel or independent work.** Several fresh contexts explore separately for
   thoroughness, or one checks another's work without seeing how it was produced.
3. **Tool overload or conflict that skills cannot fix.** The main agent measurably picks
   the wrong tools with everything loaded, or the instructions truly contradict each other.
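
For the context case, "return less" can be as small a change as the sketch below: filter
first, then hand back one page. The tool name, its parameters and the page size are
assumptions.

```python
def search_logs(lines, query, limit=20, offset=0):
    """Hypothetical tool: return one page of matching log lines, not the whole log."""
    matches = [line for line in lines if query in line]
    end = offset + limit
    return {
        "total": len(matches),  # lets the agent judge whether to narrow the query
        "lines": matches[offset:end],
        "next_offset": end if end < len(matches) else None,
    }
```

If a page like this is enough to do the job, the main agent can read it directly and the
context argument for a separate agent goes away.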

**What does not earn a separate context:**

- A different team inside the company owns it. Ownership moves to the skill and its eval.
- It has its own persona or voice. One agent should have one voice.
- Its prompt is long. A skill's body is only loaded when it is needed.
- It has many tools. Tool search loads tool definitions on demand.
- Its steps are fixed. Fixed steps are a workflow, which is plain code. Give it `fold`: the
  fixed part goes inside a tool, and whatever still needs judgment (choosing, explaining)
  goes in a skill.
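
As an illustration of the fixed-steps case, suppose a returns agent always looks up the
order, checks the return window and lists the options. The scenario, the names and the
30-day window are all hypothetical.

```python
# Hypothetical stand-ins for an orders API and a returns policy.
ORDERS = {
    "A1": {"item": "kettle", "days_since_delivery": 12},
    "B2": {"item": "lamp", "days_since_delivery": 45},
}
RETURN_WINDOW_DAYS = 30


def check_return(order_id):
    """One tool call that runs the fixed steps in order and returns the facts."""
    order = ORDERS[order_id]  # step 1: look up the order
    eligible = order["days_since_delivery"] <= RETURN_WINDOW_DAYS  # step 2: window
    options = ["refund", "exchange"] if eligible else []  # step 3: list options
    return {"item": order["item"], "eligible": eligible, "options": options}
```

Which option to suggest, and how to explain a refusal, is the judgment part. That goes in
the skill.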

**`as-tool` or `keep`.** If the subagent can do its job from one brief and hand back a
result, it is `as-tool`. That holds even if it is already reached through a tool call
today: the verdict means it stays, with a structured result and no voice of its own. Only
a subagent that must exchange several messages with the user itself, or that an outside
party controls (another company, a contract, a regulator), is `keep`.
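
The rules so far can be sketched as one function. The field names are hypothetical, and
the order of the checks (`keep`, then merges, then `as-tool`) is this sketch's own way
to break ties. It does not replace the evidence each verdict needs.

```python
from dataclasses import dataclass
from typing import Optional


@dataclass
class Findings:
    """Hypothetical record of what the audit found for one agent."""
    is_router: bool = False
    must_hold_conversation: bool = False
    outside_party_controls: bool = False
    merge_with: Optional[str] = None
    reads_large_context: bool = False
    parallel_or_independent: bool = False
    unfixable_tool_conflict: bool = False


def verdict(f):
    """Map findings to a verdict."""
    if f.is_router:
        return "main"
    if f.must_hold_conversation or f.outside_party_controls:
        return "keep"
    if f.merge_with:
        return f"merge:{f.merge_with}"
    # If the tool could return less, the better plan is often fold with a better
    # tool. Put that to the owner as an open question.
    if f.reads_large_context or f.parallel_or_independent or f.unfixable_tool_conflict:
        return "as-tool"
    return "fold"  # the default
```

Team ownership, persona, prompt length and tool count have no field here, because none of
them changes the verdict.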

**Merges.** A merge is cheap and fairly safe because it changes the main agent least: one
entry in its list instead of two. It removes a handoff and the detail lost in the handoff
summary. Rank a merge pair by the traffic of the busier of the two. Write the verdict you
expect for the merged agent, usually `fold`, in the worklist. If both subagents are thin,
the plan can fold the pair in one change instead of merging first. Say which you propose
and why.
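
A minimal sketch of the merge ranking, which also checks that both rows name each other.
It assumes traffic is a number per agent, and `rank_merges` is a hypothetical helper.

```python
def rank_merges(rows):
    """rows maps agent name to (verdict, traffic share), an assumed shape.

    Return merge pairs, ordered by the busier agent in each pair.
    """
    busiest = {}
    for name, (verdict, traffic) in rows.items():
        if not verdict.startswith("merge:"):
            continue
        other = verdict.split(":", 1)[1]
        # Both rows must carry the verdict, each naming the other.
        if other not in rows or rows[other][0] != f"merge:{name}":
            raise ValueError(f"{name} names {other}, but not the other way round")
        pair = tuple(sorted((name, other)))
        busiest[pair] = max(traffic, rows[other][1])
    return sorted(busiest, key=busiest.get, reverse=True)
```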

## Read the prompts while you are there

For each prompt, the router's included, note what the fold step will need. These go in the
"Prompt notes" section of the plan.

- rules that are really hard limits (they belong in a tool, where they can be enforced)
- persona and tone instructions (the main prompt owns voice)
- instructions about other agents ("ask the router to call X first")
- rules different teams added to the router prompt, and any that contradict each other
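
To make the hard-limit case concrete, suppose a prompt says "never refund more than 100
without approval". The rule, the amount and the tool below are hypothetical. The point is
where the check ends up.

```python
# Hypothetical limit, moved out of the prompt and into the tool.
MAX_REFUND_WITHOUT_APPROVAL = 100


def issue_refund(amount, approved=False):
    """Refuse an over-limit refund, whatever the model was told."""
    # Assumption: `approved` is set by the system, not passed in by the model.
    if amount > MAX_REFUND_WITHOUT_APPROVAL and not approved:
        return {"ok": False, "reason": "needs_approval"}
    return {"ok": True, "refunded": amount}
```

During the audit, only note the rule and the tool it belongs in. The code changes later.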

## Write the plan

Copy `templates/PLAN.md` to `single-loop/PLAN.md` and fill in every section except
"Evals" (filled in at step 1) and "Changes" (filled in as each change is made):

- **Verdicts**: one line per agent with the reason and the evidence.
- **Glue**: the code that goes away as subagents fold.
- **Prompt notes**: from the section above.
- **Worklist**: checkboxes, in this order: merges, then folds, then `as-tool` changes.
  Inside each group, highest traffic first. With no traffic data, lowest risk first:
  fewest tools that change something, and best eval coverage. The first fold also turns
  the router into the main agent (it may now answer and call tools itself), as part of
  the same change.
- **Open questions for owners**: conflicting rules, unclear ownership, tools that could
  return less.
- **Left as it is, and why**: the `keep` rows.
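
The worklist order can be sketched as a sort key. The field names are hypothetical, and
two choices are assumptions: traffic is used only when every item has it, and the count of
tools that change something outranks eval coverage.

```python
GROUP = {"merge": 0, "fold": 1, "as-tool": 2}


def order_worklist(items):
    """Sort by group, then by traffic, or by risk when traffic is missing.

    Hypothetical fields: name, group, traffic (None if unknown),
    write_tools (tools that change something), evals (eval tasks covering it).
    """
    have_traffic = all(item["traffic"] is not None for item in items)

    def key(item):
        if have_traffic:
            return (GROUP[item["group"]], -item["traffic"])
        # Assumption: fewer write tools matters more than eval coverage.
        return (GROUP[item["group"]], item["write_tools"], -item["evals"])

    return [f"- [ ] {item['group']}: {item['name']}" for item in sorted(items, key=key)]
```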

## Check in

Check in using the layout in `SKILL.md`:

- **Found**: the verdict table, one line per subagent with the single strongest piece of
  evidence, and the verdicts you are least sure of. Also say how many open questions only
  an owner can answer, and that they are in `PLAN.md`.
- **Recommend**: the order you would work the plan in, and why.
- **Need**: "Are these verdicts right?"

Do not build on a verdict the person has not seen. When they agree, tick "Verdicts agreed"
in the plan's status list.
