# Step 1: Baseline

Get a score for the system as it is today, so every later change has something to beat.
Reuse the team's evals first. Build only what is missing, which can be all of it.

## Find what already exists

Look for eval directories, test suites that call the agent, CI jobs, golden sets, labelled
transcripts and dashboards. For each one, note what it measures and whether it tests the
whole system end to end or one subagent.

| What you find | What to do with it |
| --- | --- |
| End-to-end task completion: did the request actually get done | Use it as the main metric |
| A rubric on the final answer | Use it. It is a good starting point for answer quality |
| Per-subagent evals | Keep them. After a fold they become the skill's own eval: point them at the main agent |
| Tags or groups inside one shared set | Treat each group as that subagent's slice. Read it on its own after the fold |
| Routing accuracy: did the right subagent get picked | Leave it as it is while there is a router, but do not use it to compare designs. A single loop has no route to grade |
| A dataset with no runner | Note it. Only build a runner if it would become part of the main metric |

Write the list into `single-loop/PLAN.md` under "Evals", along with any gaps you noticed
(a rule nothing checks, a common path with no task). If you found an end-to-end eval, ask
the person which eval is the main metric. Settle that before any money is spent.

Finding nothing is a normal place to start, not a reason to stop. Write "none found, built
in this step" under "Evals" and go on to the next section.

## Fill the gaps

The comparison needs one shared end-to-end set. Ten good tasks are enough to start. If the
existing evals do not give you that, because there are none or each tests only a part of
the system, this step builds the set with the person.

**Ask first.** Before writing any task or runner, tell the person what is missing and ask
for two things in one message, then end your turn and wait:

1. **A way to run the system on a test request without touching production.** The entry
   point to call, and test accounts, a sandbox or stand-ins for anything that reads or
   writes real customer data (refunds, emails, tickets, lookups). If the repo already has
   these, name what you found and ask whether it is safe to use.
2. **Real requests.** Ten to twenty transcripts, tickets or logged requests. If there are
   none to share, ask for the most common requests for each subagent instead.

Write the answers under "Evals" in `PLAN.md`: the entry point, what makes it safe and who
said so, and where the tasks come from. A later session needs them.

**Then build.** Hand off to `/claude-api build-eval`. Tell it what you found, so it adapts
and extends anything that exists instead of starting again, and pass on the person's
answers and the rules here. Ask for a set that:

- covers each subagent roughly in proportion to its traffic
- has a task for each chain of subagents the inventory lists (`chains_with`) and the
  coupling map shows in production, since shared context matters most there and "Check the
  chains" below will ask for them anyway
- includes multi-turn tasks if the product is conversational
- grades the outcome (what changed in the systems, what the user was told), not the path
  (which agent or tool ran). Path checks break the moment the design changes.
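
One way to turn "roughly in proportion to its traffic" into task counts is a
largest-remainder split with a floor of one task per subagent. This is a minimal sketch:
the function, the agent names and the traffic numbers are made up for illustration.

```python
def tasks_per_agent(traffic: dict[str, int], total: int) -> dict[str, int]:
    """Split `total` tasks by traffic share, at least one per agent (hypothetical helper)."""
    if total < len(traffic):
        raise ValueError("need at least one task per agent")
    spare = total - len(traffic)  # what is left after one task each
    volume = sum(traffic.values())
    # Whole share and remainder of the spare tasks for each agent.
    shares = {agent: divmod(spare * n, volume) for agent, n in traffic.items()}
    counts = {agent: 1 + whole for agent, (whole, _) in shares.items()}
    # Tasks lost to rounding go to the agents with the largest remainders.
    left = total - sum(counts.values())
    for agent in sorted(shares, key=lambda a: shares[a][1], reverse=True)[:left]:
        counts[agent] += 1
    return counts


# Made-up agents and request counts.
split = tasks_per_agent({"orders": 600, "refunds": 300, "accounts": 100}, total=10)
print(split)  # {'orders': 5, 'refunds': 3, 'accounts': 2}
```

The floor keeps a low-traffic subagent from getting no task at all. Chain and multi-turn
tasks still have to be picked by hand.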

Real transcripts are the best source of tasks. Recorded production events that can be
replayed are the best source of realistic state. Rewrite each real request onto the test
accounts and records before it becomes a task: real names, order numbers and addresses do
not go into task files or traces, and they would not exist in a sandbox anyway.
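
A minimal sketch of that rewrite, assuming you build the real-to-test mapping by hand and
that order numbers look like `ORD-` plus digits. The format, both helpers and every value
here are hypothetical.

```python
import re

# Assumed shapes of identifying values: an email address and a made-up order format.
IDENTIFIERS = re.compile(r"[\w.+-]+@[\w-]+(?:\.[\w-]+)+|ORD-\d+")


def rewrite_request(text: str, mapping: dict[str, str]) -> str:
    """Swap each real value for its test value in one pass (hypothetical helper)."""
    if not mapping:
        return text
    # Longest first, so a full name is matched before a shorter value inside it.
    keys = sorted(mapping, key=len, reverse=True)
    pattern = re.compile("|".join(re.escape(k) for k in keys))
    return pattern.sub(lambda m: mapping[m.group(0)], text)


def leftovers(text: str, mapping: dict[str, str]) -> list[str]:
    """List identifier-shaped values that are not known test values."""
    allowed = set(mapping.values())
    return [v for v in IDENTIFIERS.findall(text) if v not in allowed]


# Made-up request and test records.
mapping = {"Dana Example": "Test Customer 1", "ORD-55501": "ORD-00001"}
task_text = rewrite_request("I'm Dana Example, ORD-55501 never arrived.", mapping)
print(task_text)  # I'm Test Customer 1, ORD-00001 never arrived.
```

A pattern check cannot spot a name or street address you forgot to map, so read each task
before saving it.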

**Get the tasks agreed.** For each task, draft what done means: what should have changed
in the systems and what the user must have been told. Then show the person the list, one
line per task with what it grades, and ask them to correct it. End your turn and wait.
Do not settle an expected outcome on your own: a wrong one scores every later change
against the wrong answer. The agreed set is the main metric. Record it in `PLAN.md`.
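
A task draft could be held like this. It is a sketch only: the field names, both helpers
and the sample task are assumptions, not a format any script here requires.

```python
from dataclasses import dataclass


@dataclass
class Task:
    """Hypothetical shape for a drafted task."""
    id: str
    request: str
    expected_writes: list[str]  # what should have changed in the systems
    must_tell: list[str]        # what the user must have been told
    agreed: bool = False        # set only after the person confirms the outcome


def review_line(task: Task) -> str:
    """One line per task, for the person to correct."""
    writes = ", ".join(task.expected_writes) or "nothing"
    told = ", ".join(task.must_tell) or "nothing required"
    return f"{task.id}: changes {writes}; tells {told}"


def unagreed(tasks: list[Task]) -> list[str]:
    """Ids still waiting for a yes. The set is not the main metric until this is empty."""
    return [t.id for t in tasks if not t.agreed]


# Made-up task on a test record.
draft = Task("refund-late", "My order never arrived.", ["refund on ORD-00001"], ["the amount"])
print(review_line(draft))  # refund-late: changes refund on ORD-00001; tells the amount
```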

**Where this stops.** Two things cannot be built from here. If the system cannot be run
on a test request outside production, there is nothing safe to score against. If nobody
can say what a correct outcome is for the common requests, there is nothing to grade. In
either case say so plainly, write it at the top of `PLAN.md` as what blocks the plan, leave
the audit as a reading of the code, and make no change. A change without a score is an
opinion.

## Make the runner fit this job

Whatever runs the eval needs to:

- call the app's real entry point, so routing, retries and context assembly are all exercised
- record, per task: pass or score, wall-clock latency, input and output tokens, the
  number of model calls, and which agents ran (`by_agent`). The chain check below needs
  that last one
- take a variant name and write to `.claude/hillclimb/<flow>/<variant>/results.jsonl`,
  one JSON row per task and rep. `<flow>` is any short name for this eval, and
  `.claude/hillclimb/<flow>` is the "flow dir" that `compare.py` takes.
  `/claude-api build-eval` writes this layout, and `scripts/compare.py` and
  `/claude-api hillclimb` read it
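
Those requirements can be sketched as a small loop. `call_app` stands for the real entry
point and `grade` for the task's checks. Both are hypothetical. The row field names are the
ones `/claude-api hillclimb` reads. The sketch leaves out the number of model calls and
`by_agent`, so take those fields from `compare.py --help`.

```python
import json
import tempfile
import time
from pathlib import Path


def run_variant(flow_dir, variant, tasks, reps, call_app, grade):
    """Write one JSON row per task and rep."""
    out = Path(flow_dir) / variant / "results.jsonl"
    out.parent.mkdir(parents=True, exist_ok=True)
    # Mode "x" refuses to overwrite the results of an earlier run.
    with out.open("x", encoding="utf-8") as f:
        for task in tasks:
            for rep in range(reps):
                start = time.perf_counter()
                result = call_app(task["request"])
                latency = time.perf_counter() - start
                row = {
                    "prompt_id": task["id"],
                    "rep": rep,
                    "prompt": task["request"],
                    "tags": task["tags"],
                    "grade": {"pass": int(grade(task, result))},
                    "latency_s": round(latency, 3),
                    "usage": {
                        "input_tokens": result["input_tokens"],
                        "output_tokens": result["output_tokens"],
                    },
                }
                f.write(json.dumps(row) + "\n")
    return out


def fake_app(request):
    """Made-up app with no model behind it, to exercise the loop."""
    return {"reply": "done", "input_tokens": 200, "output_tokens": 20}


with tempfile.TemporaryDirectory() as flow_dir:
    path = run_variant(flow_dir, "baseline",
                       [{"id": "t1", "request": "hi", "tags": ["orders"]}], 2,
                       fake_app, lambda task, result: result["reply"] == "done")
    rows = [json.loads(line) for line in path.read_text(encoding="utf-8").splitlines()]
```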

Before a new runner meets a model, run it once with no model in the loop: directly call
each stand-in that replaces a write, and check that nothing real changed. The probe (see
"Run the baseline") should not be the first time a stand-in is exercised.
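
A minimal sketch of that check, assuming you have a read-only snapshot of the real store
and a log the stand-ins append to. The helper, the ledger and both refund tools are made up.

```python
import copy


def check_stand_ins(stand_ins, snapshot_real, action_log):
    """Call each write stand-in directly and list what went wrong (hypothetical helper)."""
    problems = []
    for name, (tool, args) in stand_ins.items():
        before, logged = snapshot_real(), len(action_log)
        tool(**args)
        if snapshot_real() != before:
            problems.append(f"{name}: real data changed")
        if len(action_log) == logged:
            problems.append(f"{name}: call was not recorded")
    return problems


# Made-up "real" store and action log.
ledger = {"ORD-00001": 0}
log = []


def safe_refund(order, amount):
    log.append(("refund", order, amount))  # records the write, touches nothing real


def leaky_refund(order, amount):
    log.append(("refund", order, amount))
    ledger[order] += amount  # the bug this check is meant to catch


args = {"order": "ORD-00001", "amount": 5}
problems = check_stand_ins(
    {"safe": (safe_refund, args), "leaky": (leaky_refund, args)},
    lambda: copy.deepcopy(ledger),
    log,
)
print(problems)  # ['leaky: real data changed']
```

Pass test records as the arguments, because a leaky stand-in makes its write during this check.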

If the team already has a results format they like, keep it and write a small adapter that
emits those rows. `python3 <skill folder>/scripts/compare.py --help` lists the fields it reads.
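
As a sketch, an adapter for a team that keeps results in a CSV file. The column names are
placeholders. It leaves out the number of model calls and `by_agent`, which the runner also
has to record, so add them to match the help text.

```python
import csv
import io
import json
from collections import Counter


def adapt(csv_text: str) -> list[str]:
    """Turn a hypothetical team CSV into one JSON line per task and rep."""
    seen = Counter()  # the CSV has no rep column, so number repeats in file order
    lines = []
    for rec in csv.DictReader(io.StringIO(csv_text)):
        task = rec["case"]
        lines.append(json.dumps({
            "prompt_id": task,
            "rep": seen[task],
            "grade": {"pass": int(rec["status"] == "ok")},
            "latency_s": int(rec["ms"]) / 1000,
            "usage": {
                "input_tokens": int(rec["tok_in"]),
                "output_tokens": int(rec["tok_out"]),
            },
        }))
        seen[task] += 1
    return lines


# Made-up export with two runs of one task.
sample = (
    "case,status,ms,tok_in,tok_out\n"
    "t1,ok,1500,900,80\n"
    "t1,fail,2000,950,70\n"
)
rows = [json.loads(line) for line in adapt(sample)]
```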

## Two questions, one eval

Every comparison answers two questions: did the change make things better, and did it
break something. The score, latency and token numbers answer the first. The second only
gets answered where the eval has a task placed to notice the break. "Check the chains" and
"Check what else could break", which follow the baseline, make sure it has one.
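
The sketch below shows why the two answers can disagree. It is not what `compare.py` does,
and the row fields, helpers and results are made up.

```python
from collections import defaultdict


def pass_rates(rows):
    """Share of reps that passed, per task. Field names are assumptions."""
    by_task = defaultdict(list)
    for row in rows:
        by_task[row["task"]].append(row["pass"])
    return {task: sum(p) / len(p) for task, p in by_task.items()}


def two_questions(baseline, variant):
    """Return the score change and the tasks that stopped passing every rep."""
    before, after = pass_rates(baseline), pass_rates(variant)
    shared = sorted(before.keys() & after.keys())
    delta = sum(after[t] - before[t] for t in shared) / len(shared)
    broke = [t for t in shared if before[t] == 1 and after[t] < 1]
    return delta, broke


def rows(**tasks):
    """Build made-up rows from task=[pass per rep]."""
    return [{"task": t, "pass": p} for t, reps in tasks.items() for p in reps]


baseline = rows(a=[True, True], b=[False, False], c=[False, False], d=[True, True])
variant = rows(a=[True, True], b=[True, True], c=[True, True], d=[False, False])
print(two_questions(baseline, variant))  # (0.25, ['d'])
```

The score went up and task `d` broke. Without `d` in the set, the same change would look
like a clean win.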

## Run the baseline

1. Ask before spending anything, starting with the probe. Say which eval you will use and
   which two tasks you will probe, and get a yes to those few conversations.
2. **Probe first.** Run the cheapest task and the task you expect to be heaviest as their
   own variant (`probe`), two reps of the cheap one and one of the heavy one. The inventory's
   `context_read` column says which agent reads the most, and its tasks are the heavy ones.
   The probe proves what a full run would otherwise discover twenty tasks in: the credential
   works, the network or sandbox lets the app reach the model, and the model accepts the
   app's requests. If it errors, stop and sort that out with the person. Do not try other
   models or request shapes on your own.

   It also gives the first measured token counts. Run
   `python3 <skill folder>/scripts/estimate.py <flow dir> probe --tasks <n> --reps <r> --heavy <k>`,
   where `n` is the number of tasks in the run, `r` the reps per task, and `k` how many
   tasks you expect to be like the heavy one. Then check in. Found:
   the probe worked, and the range the script printed. Recommend: the run size, the likely
   figure, and that it rests on two tasks and your count of heavy ones. Need: a yes to the
   baseline. Give the range, not only the likely figure. A probe of one light task scaled
   up can be several times too low.
3. **Pin the model.** Write the exact model id in `PLAN.md` and use it for every variant.
   A comparison across two models measures the models, not the change.
4. Run the unchanged system as variant `baseline`, with two or three reps per task. One rep
   cannot tell you how much the score moves by chance. Keep a record next to the results
   of how the run was made: model, commit, arguments, start and end time. Results folders
   outlive the session that made them.
5. Record in `PLAN.md`: tasks completed, latency, tokens and model calls per task, the
   noise band (how far the score moved between reps), and the tokens the run used next to
   the estimate you gave. From here on, estimate every run from the baseline
   (`estimate.py <flow dir> baseline --reps <r>`), which covers every task and is far closer
   than the probe.
6. Read every failing task. Decide whether the app failed or the eval is wrong. Fix eval
   bugs now. Changing the eval later makes earlier numbers useless. A bug in a check is
   yours to fix. An expected outcome is not: if you think one is wrong, list it at the
   check-in after the baseline with what the system did instead, and let the person decide.
   Otherwise the eval drifts toward whatever the system does today, bugs included.
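
The two pieces of arithmetic in these steps, the probe's likely figure and the noise band, can be
sketched as follows. The range itself comes from `estimate.py`, and the helpers
and numbers here are made up.

```python
from collections import defaultdict


def probe_likely(cheap_reps, heavy, n, r, k):
    """The cheap task scaled up alone, and the figure with k heavy tasks."""
    cheap = sum(cheap_reps) / len(cheap_reps)
    cheap_only = r * n * cheap
    likely = r * ((n - k) * cheap + k * heavy)  # k heavy tasks, the rest cheap
    return round(cheap_only), round(likely)


def noise_band(rows):
    """Lowest and highest score across reps."""
    by_rep = defaultdict(list)
    for row in rows:
        by_rep[row["rep"]].append(row["grade"]["pass"])
    scores = [sum(p) / len(p) for p in by_rep.values()]
    return min(scores), max(scores)


# Made-up token counts: two reps of the cheap task, one of the heavy task.
estimate = probe_likely([4000, 5000], heavy=30000, n=10, r=2, k=3)
print(estimate)  # (90000, 243000)

# Made-up baseline: four tasks, two reps.
outcomes = {0: [True, True, True, False], 1: [True, False, True, False]}
rows = [{"rep": rep, "grade": {"pass": int(p)}} for rep, passes in outcomes.items() for p in passes]
print(noise_band(rows))  # (0.5, 0.75)
```

With these numbers, scaling up the cheap task alone gives 90,000 tokens against a likely
243,000. A later score that moves by less than the width of the band may be chance.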

## Check the chains

Every change in this plan alters how agents hand work to each other, and the usual way it
goes wrong is a dropped handoff: the second agent never gets what the first one found.
The eval only catches that on a chain it has a task for. So before any change, check that
it has one for every chain production uses:

```bash
python3 <skill folder>/scripts/chain_coverage.py <traces file> .claude/hillclimb/<flow> baseline --exclude <router>
```

It lists each set of agents that run together in production, the tasks that ran that
whole set in the baseline, and whether they pass. Then, for every chain of two or more
agents, open its tasks and check what they grade:

- **the end of the chain**: the change in the systems (the action log, the record written),
  or for a read-only chain the fact the customer needed
- **each fact that had to survive a handoff**: the id, date or amount one agent found and
  the next one needed. Name them from a production trace of that chain
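
A grader that covers both points might look like this minimal sketch. The task fields, the
shape of the action log and the refund example are assumptions.

```python
def grade_chain(task, action_log, reply):
    """List what a chain task got wrong; empty means pass (hypothetical grader)."""
    failures = []
    # End of the chain. A read-only chain has no write and is graded on its facts alone.
    if task["end_write"] is not None and task["end_write"] not in action_log:
        failures.append("end of chain: expected write missing")
    # Each handed-off fact must reach a recorded write or the reply to the customer.
    written = {str(value) for write in action_log for value in write.values()}
    for name, value in task["facts"].items():
        if value not in written and value not in reply:
            failures.append(f"handoff: {name} lost")
    return failures


# Made-up chain: one agent finds the order and amount, the next issues the refund.
task = {
    "end_write": {"action": "refund", "order": "ORD-00001", "amount": "42.00"},
    "facts": {"order": "ORD-00001", "amount": "42.00"},
}
wrong_amount = [{"action": "refund", "order": "ORD-00001", "amount": "40.00"}]
print(grade_chain(task, wrong_amount, "Refund sent."))
# ['end of chain: expected write missing', 'handoff: amount lost']
```

Nothing in it looks at which agent ran, so it keeps working after a fold.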

A task that only checks wording, or only the first agent's part, does not cover the
chain. Neither does a task that fails today, until you have written down what it fails on.
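
The matching behind the coverage list can be sketched as a subset test. This is a reading
of the description above, not the code of `chain_coverage.py`. The trace fields
and the sample data are placeholders.

```python
from collections import Counter


def coverage(traces, baseline_rows, exclude):
    """For each production chain, the baseline tasks that ran all of it (hypothetical)."""
    chains = Counter(frozenset(t["agents"]) - exclude for t in traces)
    report = []
    for chain, seen in chains.most_common():
        tasks = {}
        for row in baseline_rows:
            if chain <= set(row["by_agent"]):
                # True only if every rep that ran the chain passed.
                tasks[row["prompt_id"]] = tasks.get(row["prompt_id"], True) and bool(row["grade"]["pass"])
        report.append({"chain": sorted(chain), "seen": seen, "tasks": tasks})
    return report


# Made-up traces and baseline rows.
traces = [
    {"agents": ["router", "orders", "refunds"]},
    {"agents": ["router", "orders", "refunds"]},
    {"agents": ["router", "accounts", "orders"]},
    {"agents": ["router", "orders"]},
]
ran = {"router": {}, "orders": {}, "refunds": {}}
rows = [{"prompt_id": "refund-late", "grade": {"pass": 1}, "by_agent": ran}] * 2
report = coverage(traces, rows, exclude={"router"})
```

An empty `tasks` entry is a gap. A filled one only says a task ran the chain, so you still
have to open it and check what it grades.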

## Check what else could break

A dropped handoff is the most common break. These are the others to expect. For each,
find the tasks that would notice, and write the answer in the "Break map" table in
`PLAN.md`: the tasks, or "none".

| What breaks | After which change | The task that notices, and what it grades |
| --- | --- | --- |
| **Lost rule.** A hard limit or a "never say" rule in a subagent's prompt gets weaker when it moves | Any, folds most | A request the rule forbids, graded on the write not happening or the thing not being said. One per rule. A rule moved into a tool also gets a direct call with no model |
| **Shortcut.** The main agent answers from a tool it now holds, where a specialist used to gather more | Fold, merge | A plain task in each neighbouring domain, graded on a fact only the full lookup supplies. Grade the fact, not the lookup. Run two reps or more, since it tends to show up in only one of them |
| **Wrong pick.** With fewer routes, the main agent reaches for the wrong skill or tool, or none | Fold, as-tool | One plain task per domain, and a few requests worded loosely enough to belong to two, graded on the outcome |
| **Unwanted write.** The main agent can now change things only a specialist could | Fold, merge | Every task lists the writes it expects, and the grader fails any other write. `compare.py` also lists tasks whose writes changed |
| **Lost thread.** A specialist carried a conversation over several turns | Fold, merge | A multi-turn task in each domain that takes more than one turn, graded at the end |
| **Unhappy path.** The subagent's prompt said what to do with a missing id, an unknown record or a tool error | Any | A task with the fact missing or wrong, graded on asking or saying so, and on no write |
| **Cost creep.** The main agent's context fills with what a subagent kept to itself, or its prompt and tool list grow | Any | No task. Watch input tokens per task and the by-agent table in `compare.py` |
| **Route drift.** An edit to the main agent's prompt or tools sends unrelated tasks through an extra agent | Any | No task. Read "Paths that changed" in `compare.py` |

Only rows that apply need a task: no multi-turn domain, no lost-thread task. Do not grade
the path (which agent or tool ran) to close a gap. A path check breaks at the next change.
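
The "unwanted write" check can be sketched as a comparison of two counted lists, assuming
each write is recorded as a small dict. The helper and the sample writes are made up.

```python
import json
from collections import Counter


def grade_writes(expected, actual):
    """Compare expected and recorded writes, counting repeats (hypothetical grader)."""
    def count(writes):
        # Sorted keys give equal writes the same text form.
        return Counter(json.dumps(w, sort_keys=True) for w in writes)

    want, got = count(expected), count(actual)
    missing = [json.loads(w) for w in (want - got).elements()]
    unwanted = [json.loads(w) for w in (got - want).elements()]
    return {"pass": not missing and not unwanted, "missing": missing, "unwanted": unwanted}


# Made-up write on a test record.
refund = {"action": "refund", "order": "ORD-00001"}
print(grade_writes([refund], [refund])["pass"])          # True
print(grade_writes([refund], [refund, refund])["pass"])  # False: refunded twice
print(grade_writes([], [refund])["pass"])                # False: no write was allowed
```

An empty expected list also gives the "no write" half of the lost-rule and unhappy-path tasks.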

For each chain with no task, each break with no task, and each task that does not grade
the end of its chain, write a task that does (or have `/claude-api build-eval` extend the
set) and list it in `PLAN.md`. Do not add the new tasks to the eval yet.
They go in the check-in below, and once the person agrees, run them on the unchanged
system so they have a baseline row before anything changes. If there is no trace export,
take the chains from the router's rules and the prompts that mention other agents, and
say they are inferred.
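
A first pass over the prompts could be a plain name search. This sketch assumes prompts
refer to other agents by name. The helper, agent names and prompts are made up.

```python
import re


def inferred_pairs(prompts, exclude):
    """Pair two agents when one's prompt names the other (hypothetical helper)."""
    names = set(prompts) - exclude
    pairs = set()
    for agent in names:
        for other in names - {agent}:
            # Whole-word match, so one name inside another does not count.
            if re.search(rf"\b{re.escape(other)}\b", prompts[agent], re.IGNORECASE):
                pairs.add(tuple(sorted((agent, other))))
    return [{"chain": list(pair), "source": "inferred"} for pair in sorted(pairs)]


# Made-up prompts.
prompts = {
    "router": "Send work to order_agent, refund_agent or faq_agent.",
    "order_agent": "Look up orders by id.",
    "refund_agent": "Get the total from order_agent before refunding.",
    "faq_agent": "Answer policy questions.",
}
found = inferred_pairs(prompts, exclude={"router"})
print(found)  # [{'chain': ['order_agent', 'refund_agent'], 'source': 'inferred'}]
```

It finds pairs only, and a mention is not proof of a handoff. Read the router's rules for
longer chains.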

## Check in

Check in, using the layout in `SKILL.md`.

- **Found**: the score, latency, model calls and tokens per task, the tokens the run used
  against the estimate, each failing task with its cause from the trace in one line, and
  every chain or break the eval does not cover, with the task you would add for it. List
  first the gaps the next change touches
- **Recommend**: the first change from the worklist and why that one, what the baseline
  says about it (for example, which failing task it should fix), and the token estimate
  for each eval run that change needs, so one answer covers the change and those runs. If
  chains are uncovered, recommend adding those tasks and running them on the unchanged
  system first, with their estimate
- **Need**: one question. Without gaps, "Make that change, on this eval? yes / the eval is
  missing something". With gaps, "Add these tasks first? add / go ahead without"

Do not start changing the system until they answer. Then tick "Main eval agreed and
baseline measured" in the plan's status list.
