# Step 2: Merge two subagents

Use this for a row whose verdict is `merge:<other>`: two subagents that chain on each
other's output, read the same data, or run together in most traces. Merging removes a
handoff, and with it the loss of detail that comes from passing only a summary across.

Do one pair at a time.

## Before you change anything

Run `python3 <skill folder>/scripts/chain_coverage.py <traces file> .claude/hillclimb/<flow> baseline --exclude <router> --agent <name>`
once for each agent in the pair. Every chain it lists needs a baseline task that runs the
whole chain and grades its end, as step 1 describes. Then read the "Break map" in `PLAN.md`
and find the breaks this kind of change can cause. If a chain or a break this change touches
has no task, stop and say so. A chain must have its task before you make the change. A gap
in the break map is the person's call, as "No change without a task on its chains" in
`SKILL.md` says. A change measured on an eval that cannot see its chains has not been
measured.
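
A minimal sketch of this check, which keeps the two kinds of gap apart. The `Task` shape,
the `find_gaps` helper and the sample names are hypothetical. They are not the output
format of `chain_coverage.py`.

```python
from dataclasses import dataclass, field


@dataclass
class Task:
    """Hypothetical summary of one baseline task."""
    chain: tuple[str, ...]  # agents the task runs, in order
    grades_end: bool        # whether the grader checks the end of the chain
    breaks: set[str] = field(default_factory=set)  # break-map rows it would catch


def find_gaps(chains, breaks, tasks):
    """Return (chains with no task, breaks with no task)."""
    # A task covers a chain only if it runs that whole chain and grades its end.
    covered = {task.chain for task in tasks if task.grades_end}
    watched = set().union(*(task.breaks for task in tasks))
    chain_gaps = [chain for chain in chains if chain not in covered]
    break_gaps = [name for name in breaks if name not in watched]
    return chain_gaps, break_gaps


# Hypothetical data: the second task runs its chain but does not grade the end.
tasks = [
    Task(("orders", "shipping"), True, {"lost id"}),
    Task(("shipping", "refunds"), False),
]
chain_gaps, break_gaps = find_gaps(
    [("orders", "shipping"), ("shipping", "refunds")],
    ["lost id", "lost rule"],
    tasks,
)
print(chain_gaps)  # [('shipping', 'refunds')]
print(break_gaps)  # ['lost rule']
```

Stop if either list is not empty. The first list needs new tasks. The second goes to the
person as a question.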

## Make the change

1. **Read both prompts and tool lists side by side.**
2. **Write one prompt.** Keep the procedure and domain knowledge from both. Delete the
   instructions about each other ("you need a tracking id, ask the router to call orders
   first"), since one agent now does both jobs. Where the two prompts contradict each
   other, do not pick a side silently. List the conflict in `PLAN.md` for the owners.
3. **Combine the tools.** Remove duplicate wrappers around the same API. If one tool's
   output is always the other's input, write one tool that does both lookups and returns
   both results. Group tools by what the user wants, not by API.
4. **Update the router.** One entry instead of two. Delete the rules about calling one
   before the other.
5. **Keep the old pair's code and prompts in the repo, out of the router's sight,** until
   the person says keep. The variant you score offers only the merged agent.
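
A minimal sketch of combining tools, assuming an orders lookup whose tracking id always
feeds a shipment lookup. The function names, fields and data are hypothetical stand-ins
for the real APIs.

```python
# Hypothetical stand-ins for the two backing APIs.
ORDERS = {
    "A1": {"order_id": "A1", "tracking_id": "T9"},
    "A2": {"order_id": "A2", "tracking_id": None},  # not shipped yet
}
SHIPMENTS = {"T9": {"status": "in transit"}}


def get_order(order_id):
    """Old tool of the first agent."""
    return ORDERS.get(order_id)


def get_shipment(tracking_id):
    """Old tool of the second agent. Its input came from get_order."""
    return SHIPMENTS.get(tracking_id)


def where_is_my_order(order_id):
    """Merged tool: does both lookups and returns both results."""
    order = get_order(order_id)
    if order is None:
        return {"error": f"no order {order_id}"}
    tracking_id = order["tracking_id"]
    # The id is passed in code, so it cannot be dropped or retyped in a summary.
    shipment = get_shipment(tracking_id) if tracking_id else None
    return {"order": order, "shipment": shipment}


print(where_is_my_order("A1")["shipment"])  # {'status': 'in transit'}
```

The merged tool is named for the user's question rather than for either API, and it returns
the order as well so the agent does not need a second call to see it.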

If both subagents are thin and the merged agent would obviously be folded next, you can
skip the merge and fold the pair straight into the main agent with step 3 of this skill.
That still counts as one change with one eval run.

## Measure

1. Run the eval as the next variant.
2. Write `change.md` in the variant directory. The first line says what changed, in one
   sentence. The rest says why.
3. Compare with the last variant that was kept:

   ```bash
   python3 <skill folder>/scripts/compare.py .claude/hillclimb/<flow> <last kept variant> <this variant>
   ```

4. **Read the chain tasks.** For every task that runs both agents of the pair, open the
   trace even if it passed, and check that what the first half found (the id, the date)
   was actually used by the second half. A merge that passes by luck shows up here.
5. **Read the neighbours' tasks.** The merged agent holds both tool sets. Check that tasks
   which used to need only one of the pair did not get slower or start making calls they
   do not need, and that agents which ran before or after the pair still get what they
   were given before. "Paths that changed" in the comparison lists tasks whose route moved.
6. **Prove any rule you moved.** If a hard limit from either prompt went into a tool, call
   the tool directly with a case that must be refused, and keep that as a unit test.
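
Two of these checks can be sketched in code: whether the second half used what the first
half found, and whether a moved limit refuses. The tool-call shape, `issue_refund` and the
limit of 100 are hypothetical. Swap in your trace format and your own rule.

```python
def unused_findings(found, later_calls):
    """Return the names of values the first half found that no later call received.

    Assumes a hypothetical call shape, {"tool": ..., "args": {...}}, with flat args.
    """
    used = {str(value) for call in later_calls for value in call["args"].values()}
    return [name for name, value in found.items() if str(value) not in used]


REFUND_LIMIT = 100  # hypothetical hard limit moved from a prompt into the tool


class Refused(Exception):
    """Raised when a tool call breaks a hard limit."""


def issue_refund(amount):
    """Hypothetical tool that now enforces the limit itself."""
    if amount > REFUND_LIMIT:
        raise Refused(f"refund of {amount} is over the limit of {REFUND_LIMIT}")
    return {"refunded": amount}


def test_refund_over_limit_is_refused():
    """Call the tool directly, with no model involved, on a case it must refuse."""
    try:
        issue_refund(REFUND_LIMIT + 1)
    except Refused:
        return
    raise AssertionError("a refund over the limit was not refused")


test_refund_over_limit_is_refused()
calls = [{"tool": "get_shipment", "args": {"tracking_id": "T9"}}]
print(unused_findings({"id": "T9", "date": "2024-05-01"}, calls))  # ['date']
```

`unused_findings` only points at traces to read first. It misses a value that was used in
the final answer or reformatted on the way, so it does not replace opening the trace.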

## Decide

This section is what you recommend at the check-in. The person makes the call.

- **Holds:** recommend keeping it. Once kept, delete the old pair's code and prompts, add
  a row for the merged agent to the inventory and give it its own verdict.
- **Unclear:** the variant is worse by a single rep on a task the merge should not touch,
  and the trace shows no cause. Recommend more reps, as "When a result is unclear" in
  `SKILL.md` describes.
- **Worse:** read the traces of the tasks that got worse before changing anything. The
  usual causes are a rule lost in the merged prompt, or a tool description that no longer
  says when to use it. Recommend the fix, and if the person agrees, make it and rerun as
  the next variant. A fix is a change like any other: its own variant, its own comparison.
- **Still worse after a fix:** recommend reverting, and note what you learned in `PLAN.md`.
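
The four cases can be sketched as one rule. The `Regression` fields and `recommend` are
hypothetical, and treating several single-rep drops as still unclear is an assumption.

```python
from dataclasses import dataclass


@dataclass
class Regression:
    """Hypothetical record of one task that got worse."""
    reps_worse: int    # how many more reps failed than in the last kept variant
    touched: bool      # whether the merge should affect this task
    cause_found: bool  # whether the trace shows a cause


def recommend(regressions, after_fix=False):
    """Return a recommendation for the check-in. The person still decides."""
    if not regressions:
        return "keep"
    # Assumption: the result is unclear only if every regression looks like noise.
    if all(r.reps_worse == 1 and not r.touched and not r.cause_found
           for r in regressions):
        return "more reps"
    return "revert" if after_fix else "fix"


print(recommend([Regression(1, False, False)]))  # more reps
print(recommend([Regression(2, True, True)]))    # fix
```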

## Check in

Check in, using the layout in `SKILL.md`.

- **Found:** the comparison table, every task that changed with its cause from the trace,
  any task whose route changed, what you edited in the main agent's prompt, and anything
  you skipped.
- **Recommend:** keep, fix or revert, or more reps when the result is unclear, with the
  reason. Add the next item on the worklist with its token estimate from the baseline
  (`estimate.py`), shown next to what this run used.
- **Need:** one question, "Keep it and go on to <next item>? keep and go on / keep and
  stop / fix / revert".

The person decides. Then tick the item in `PLAN.md` with the numbers and their decision.
