# Step 3: Fold a subagent into the main agent

Use this for a row whose verdict is `fold`. The subagent's knowledge becomes a skill, its
API calls become tools the main agent calls directly, and its route goes away.

Do one subagent at a time.

The first fold also turns the router into the main agent: it may now answer the user and
call tools itself, so its "never answer, always delegate" rules go. That is part of the
same change and the same eval run.

## Before you change anything

Run `python3 <skill folder>/scripts/chain_coverage.py <traces file> .claude/hillclimb/<flow> baseline --exclude <router> --agent <name>`
for the subagent you are folding, and for any subagent that shares a tool with it. Every
chain the script lists needs a baseline task that runs the whole chain and grades its end,
as step 1 describes. Then read the "Break map" in `PLAN.md` and find the rows for breaks
this kind of change can cause. If a chain or a break this change touches has no task, stop
and say so. A chain needs its task before the change. A gap in the break map is the
person's call, as "No change without a task on its chains" in `SKILL.md` says. A change
measured on an eval that cannot see its chains has not been measured.
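
A minimal sketch of the coverage rule, to show what "runs the whole chain and grades its
end" asks of a task. It is not `chain_coverage.py` and does not read its output. The agent
names, the `path` and `graded` fields, and the reading of a chain as adjacent agents in
order are all assumptions.

```python
def runs_whole_chain(path, chain):
    """True if the chain's agents appear in the path back to back and in order."""
    n = len(chain)
    return any(tuple(path[i:i + n]) == chain for i in range(len(path) - n + 1))


def uncovered_chains(chains, tasks):
    """Return the chains that no task both runs in full and grades at the last agent."""
    return [
        chain for chain in chains
        if not any(
            runs_whole_chain(task["path"], chain) and chain[-1] in task["graded"]
            for task in tasks
        )
    ]


# Hypothetical data: the agent names and task fields are made up for illustration.
chains = [("orders", "returns"), ("returns", "billing")]
tasks = [
    {"path": ["orders", "returns"], "graded": {"returns"}},
    # Runs the second chain but never grades its end, so it does not count.
    {"path": ["returns", "billing"], "graded": {"returns"}},
]
print(uncovered_chains(chains, tasks))  # [('returns', 'billing')]
```

A non-empty result is the signal to stop and say so.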

## Sort the subagent's prompt

Go through the prompt line by line. Each line is one of five kinds, and its kind decides
where it goes.

| What the line is | Where it goes |
| --- | --- |
| Procedure and domain knowledge: how to do the job, what order, what to watch for | The skill body |
| A hard limit: "never do X unless Y", policy checks, approval rules | Into the tool, where it is enforced. The skill can still explain the rule so the agent can explain an outcome |
| Facts and reference material: policies, definitions, specs | A reference file inside the skill, or a lookup tool if it is large or changes often |
| Persona, tone, greetings | Deleted. The main system prompt owns the voice |
| Instructions written for an older model: shouting, "think step by step", reminders to use tools | Deleted |

If nothing is left for the skill body, there is no skill. A thin subagent often turns into
tools alone, and that is a good result.
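
One way to make sure no line is dropped by accident is to record the sort and refuse to
finish while a line has no kind. This is a sketch: you still judge each line yourself, and
the kind names, the `sort_prompt` helper and the sample prompt are hypothetical.

```python
# The five kinds from the table, under hypothetical short names.
DESTINATION = {
    "procedure": "skill body",
    "hard_limit": "tool",
    "reference": "reference file or lookup tool",
    "persona": "deleted",
    "old_model": "deleted",
}


def sort_prompt(lines, kinds):
    """Group prompt lines by destination. `kinds` maps a 1-based line number to a kind."""
    missing = [n for n, text in enumerate(lines, 1) if text.strip() and n not in kinds]
    if missing:
        raise ValueError(f"unsorted lines: {missing}")
    placed = {}
    for n, text in enumerate(lines, 1):
        if text.strip():  # blank lines need no destination
            placed.setdefault(DESTINATION[kinds[n]], []).append(text)
    return placed


# A made-up subagent prompt, sorted by hand.
prompt = [
    "You are a cheerful returns assistant.",
    "Look up the order before discussing a return.",
    "Never create a return after 30 days.",
    "Think step by step.",
]
placed = sort_prompt(
    prompt, {1: "persona", 2: "procedure", 3: "hard_limit", 4: "old_model"}
)
needs_skill = "skill body" in placed  # False would mean tools alone
print(placed["tool"])  # ['Never create a return after 30 days.']
```

The lines under `tool` are the rules each tool has to enforce.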

## Write the skill

Start from `templates/skill-template.md`. `/skill-creator` can draft and check it.

The description is the only part the agent sees before it decides to load the skill, so it
carries the most weight:

- Say what the skill covers and when to load it, in the words a user would use.
- Keep it to a sentence or two.
- Make it distinct from every other skill's description. When two skills sound alike, the
  agent picks between them more or less at random.
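
A rough first check for descriptions that sound alike is word overlap (Jaccard similarity).
This is a sketch of a stand-in technique, not how an agent chooses a skill. The stop words,
the 0.5 threshold and the sample skills are assumptions.

```python
import re
from itertools import combinations

# Assumed list of words too common in descriptions to tell skills apart.
STOP = {"a", "an", "and", "for", "or", "the", "to", "use", "user", "when"}


def words(description):
    """Lowercase words of a description, minus the stop words."""
    return set(re.findall(r"[a-z]+", description.lower())) - STOP


def similar_pairs(descriptions, threshold=0.5):
    """Return name pairs whose shared words reach `threshold` (assumed) of all their words."""
    pairs = []
    for (name_a, text_a), (name_b, text_b) in combinations(descriptions.items(), 2):
        a, b = words(text_a), words(text_b)
        if a | b and len(a & b) / len(a | b) >= threshold:
            pairs.append((name_a, name_b))
    return pairs


# Hypothetical skills.
skills = {
    "returns": "Use when the user asks about an order problem.",
    "refunds": "Use when the user asks about an order payment problem.",
    "shipping": "Track a parcel or change its delivery address.",
}
print(similar_pairs(skills))  # [('returns', 'refunds')]
```

It misses synonyms, so an empty result does not prove the descriptions are distinct.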

Write the body the way you would brief a capable colleague: the goal, the steps that are
not obvious, and the reason behind each rule. Leave out what the model would do anyway.

## Build the tools

Start from `templates/tool_spec.md` for each one.

- **Group by what the user wants, not by API.** If the subagent always called three
  endpoints in a row, that is one tool.
- **Put preconditions inside the tool.** If B needs A's result, B checks for it and
  returns a message the agent can act on ("No return was created. The order was delivered
  52 days ago and the window is 30 days.") instead of relying on the agent to remember the
  order of operations.
- **Return raw results.** The main agent should see the data, not another model's summary
  of it.
- **Mark the tools that change something**, so the harness can put an approval step in
  front of them.
- **Reuse.** If another subagent already wraps the same API, the main agent needs it once.
- **Only run what you declared.** The code that executes the main agent's tool calls
  should accept the tools it was given and nothing else. Do not pass an arbitrary tool
  name through to a shared backend.
- **Prove a moved rule with a direct call.** When a rule moves from the prompt into a
  tool, call the tool yourself with a case that breaks the rule and check it refuses. Make
  that a unit test. The eval cannot show this: a task that passes because the model never
  tried the forbidden action says nothing about what the tool would have done.
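
A minimal sketch of several of these points together: a precondition inside the tool, a
mark on the tool that changes something, a dispatcher that runs only declared tools, and a
direct-call test of the moved rule. The 30-day window and the refusal wording come from the
list above. The function names, the in-memory orders, the fixed date and the `approve`
callback are hypothetical.

```python
from datetime import date, timedelta

WINDOW_DAYS = 30
TODAY = date(2025, 3, 1)  # stand-in for the server clock; never a model-supplied argument

# Hypothetical in-memory backend.
ORDERS = {
    "old": {"delivered": TODAY - timedelta(days=52)},
    "new": {"delivered": TODAY - timedelta(days=3)},
}
RETURNS = []


def create_return(order_id):
    """Check the order and the window, then create the return or say why not."""
    order = ORDERS.get(order_id)
    if order is None:
        return {"ok": False, "message": f"No return was created. No order {order_id}."}
    age = (TODAY - order["delivered"]).days
    if age > WINDOW_DAYS:
        return {
            "ok": False,
            "message": f"No return was created. The order was delivered {age} days ago "
                       f"and the window is {WINDOW_DAYS} days.",
        }
    record = {"order_id": order_id, "days_since_delivery": age}
    RETURNS.append(record)
    return {"ok": True, "return": record}  # the raw record, not a summary of it


# The only tools the main agent may call, with the ones that change something marked.
TOOLS = {"create_return": {"fn": create_return, "changes_state": True}}


def run_tool(name, args, approve):
    """Run a declared tool. `approve` is a hypothetical hook into the approval step."""
    tool = TOOLS.get(name)
    if tool is None:
        return {"ok": False, "message": f"Unknown tool: {name}"}
    if tool["changes_state"] and not approve(name, args):
        return {"ok": False, "message": "Not approved. Nothing was changed."}
    return tool["fn"](**args)


def test_refuses_outside_window():
    """Call the tool directly with a case that breaks the rule. No model is involved."""
    before = len(RETURNS)
    result = create_return("old")
    assert not result["ok"]
    assert len(RETURNS) == before  # it refused and wrote nothing


test_refuses_outside_window()
```

The test checks the side effect as well as the message, because a tool that reports a
refusal after writing the record has not enforced the rule.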

## Wire it into the main agent

1. Give the main agent the new tools.
2. Put the skill where the main agent loads skills from. If the harness has no way to load
   skills on demand, add one: list each skill's name and description in the system prompt
   and give the agent a `load_skill` tool that returns the body.
   `templates/skill_loader.py` shows this in about forty lines.
3. Remove the subagent's route from the router, and delete the router rules about it. The
   system prompt should get shorter in this step. If you find yourself adding to it, that
   content probably belongs in the skill.
4. If the main agent now carries more than about 30 to 50 tool definitions, defer the less
   common ones behind tool search so they are loaded on demand.
5. Keep the subagent's code and prompt in the repo, unused, until the person decides to
   keep the fold. Its route is already gone from the router (item 3), so the variant you
   score is the system you would keep.
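
The on-demand loading in item 2 can be sketched as follows. This is not the contents of
`templates/skill_loader.py`. Only the `load_skill` name comes from the step; the in-memory
skill, the other helpers and the `HIDE_SKILLS` switch are hypothetical.

```python
import os

# Hypothetical skill held in memory; a real harness would read it from disk.
SKILLS = {
    "returns": {
        "description": "Return an item or check whether an order can still be returned.",
        "body": "Look up the order first, then explain the return window.",
    },
}


def visible_skills():
    """All skills except those named in HIDE_SKILLS (assumed, comma separated)."""
    hidden = {name.strip() for name in os.environ.get("HIDE_SKILLS", "").split(",")}
    return {name: skill for name, skill in SKILLS.items() if name not in hidden}


def skill_index():
    """The system prompt text: names and descriptions only, never the bodies."""
    skills = visible_skills()
    if not skills:
        return ""
    lines = [f"- {name}: {skill['description']}" for name, skill in skills.items()]
    return "\n".join(["Skills you can load with load_skill:", *lines])


def load_skill(name):
    """The tool the agent calls: return the body, or a message it can act on."""
    skill = visible_skills().get(name)
    if skill is None:
        return f"No skill named {name}."
    return skill["body"]


print(skill_index())
```

Both the index and the tool go through `visible_skills`, so a hidden skill leaves the
prompt and cannot be loaded by a guessed name.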

## Measure

1. Run the eval as the next variant and write `change.md` in the variant directory (first
   line: what changed).
2. Compare with the last variant that was kept:

   ```bash
   python3 <skill folder>/scripts/compare.py .claude/hillclimb/<flow> <last kept variant> <this variant>
   ```

3. **Read the chain tasks.** For every task that runs this subagent's work together with
   another agent's, open the trace even if it passed. Check that what one side found (the
   id, the date, the eligibility result) was actually used by the other. A fold removes one
   handoff and can leave the ones around it worse.
4. **Read the neighbours' tasks, not only this domain's.** A fold gives the main agent
   tools that subagents still in place may also start from. With a lookup in hand, the
   main agent can answer a neighbouring question itself, from less than the subagent would
   have gathered, and stop delegating. Open the traces of tasks in domains that share a
   tool with this one even if they passed, of any task that got worse, and of any task
   listed under "Paths that changed" in the comparison. In the kit's own example run, this
   showed up as one failing rep out of several. The fix is either to say in the tool
   description what the tool does not cover, or to fold or merge the neighbour next. Run
   whichever you choose as its own variant.
5. **Check the skill is doing something.** Run the tasks that touch this domain once more
   with the skill removed and the tools left in, as its own variant with the same reps. If
   the score is the same, the model does not need the skill. This check is a paid run, so
   include it when you first say how big the fold is, and use a switch that hides the
   skill (`templates/skill_loader.py` has one) so the check needs no code change. If the
   skill turns out not to be needed, recommend deleting it and keeping the tools. Taking a
   skill out changes the prompt every task sees, and the system you would then keep has
   been run without the skill only on that domain's tasks. Running the whole eval without
   the skill is a further paid run that no earlier yes covers: put it to the person at the
   check-in, with its estimate.
6. If the subagent had its own eval, point it at the main agent and keep it next to the
   skill. It is now the skill's eval, and the owning team keeps running it.
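
Items 3 and 4 amount to a reading list, which can be sketched as follows. It does not parse
the output of `compare.py`. The task fields, domain names and tool names are hypothetical,
and it assumes both variants ran the same number of reps.

```python
def traces_to_read(tasks, folded, tools_by_domain):
    """Map each task id whose trace needs reading to the reasons why."""
    # Neighbours are the other domains that share at least one tool with the folded one.
    neighbours = {
        domain for domain, tools in tools_by_domain.items()
        if domain != folded and tools & tools_by_domain[folded]
    }
    reading = {}
    for task in tasks:
        why = []
        if folded in task["domains"] and len(task["domains"]) > 1:
            why.append("chain")  # read even if it passed
        if task["domains"] & neighbours:
            why.append("neighbour")  # read even if it passed
        if task["passed_after"] < task["passed_before"]:
            why.append("worse")
        if task["path_changed"]:
            why.append("path changed")
        if why:
            reading[task["id"]] = why
    return reading


# Hypothetical domains, tools and pass counts, for illustration only.
tools_by_domain = {
    "returns": {"get_order", "create_return"},
    "billing": {"get_order", "refund"},
    "account": {"get_profile"},
}
tasks = [
    {"id": "t1", "domains": {"returns", "account"},
     "passed_before": 3, "passed_after": 3, "path_changed": False},
    {"id": "t2", "domains": {"billing"},
     "passed_before": 3, "passed_after": 2, "path_changed": True},
    {"id": "t3", "domains": {"account"},
     "passed_before": 3, "passed_after": 3, "path_changed": False},
]
print(traces_to_read(tasks, "returns", tools_by_domain))
# {'t1': ['chain'], 't2': ['neighbour', 'worse', 'path changed']}
```

`t1` is on the list although its score did not move: a pass does not show that the handoff
was used.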

## Decide

This section is what you recommend at the check-in. The person makes the call.

- **Holds:** recommend keeping it. Once the person agrees, delete the subagent and its
  prompt. Its route left the router when you wired the fold in, so this removes code no
  model could reach and needs no new run.
- **Unclear:** worse by a single rep on a task the fold should not touch, with no cause in
  the trace. Recommend more reps, as "When a result is unclear" in `SKILL.md` describes.
- **Close, or worse on a few tasks:** read those traces. The usual causes are a skill
  description that does not trigger, a rule that was dropped, a tool that returns too
  little, or the main agent answering a neighbour's question with a tool it just gained.
  `/claude-api hillclimb` can iterate on the skill and tool descriptions against the eval.
  Recommend the fix, and if the person agrees, make it and rerun as the next variant.
- **Still worse:** recommend reverting, keeping the subagent, and changing its verdict to
  `as-tool`. Write down which tasks it lost on. That is useful to whoever tries again after
  a model upgrade.
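
A rough sketch of how the four outcomes order themselves, assuming you have already read
the traces. The field names are hypothetical, and treating "still worse" as "worse after a
fix was tried" is one reading of the list. It suggests a recommendation and does not
replace the person's call.

```python
def recommend(drops, fix_tried):
    """Suggest an outcome. `drops` has one (hypothetical) record per task that got worse."""
    if not drops:
        return "keep"
    if len(drops) == 1:
        drop = drops[0]
        # One rep, on a task the fold should not touch, with nothing in the trace.
        if drop["reps_lost"] == 1 and not drop["touched"] and drop["cause"] is None:
            return "more reps"
    # Assumption: a loss that survives a fix counts as "still worse".
    return "revert" if fix_tried else "fix"


noise = {"reps_lost": 1, "touched": False, "cause": None}
dropped_rule = {"reps_lost": 2, "touched": True, "cause": "rule was dropped"}
print(recommend([noise], fix_tried=False))         # more reps
print(recommend([dropped_rule], fix_tried=False))  # fix
```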

## Check in

Check in, using the layout in `SKILL.md`.

- **Found:** the comparison table, the result with and without the skill, every task that
  changed with its cause from the trace, any task whose route changed, what you edited in
  the main agent's prompt, and anything you skipped.
- **Recommend:** keep, fix or revert, or more reps when the result is unclear, with the
  reason. Add the next item on the worklist with its token estimate from the baseline
  (`estimate.py`, shown next to what this run used).
- **Need:** one question, "Keep it and go on to <next item>? keep and go on / keep and
  stop / fix / revert".

The person decides. Then tick the item in `PLAN.md` with the numbers and their decision.
