# Step 4: Keep a subagent, called as a tool

Use this for a row whose verdict is `as-tool`, and for any subagent that lost its fold
comparison. The subagent keeps its own context. What changes is how it is reached: the
main agent calls it like any other tool, gets a structured result back, and stays in
charge of the conversation.

This needs no rewrite of the subagent, which makes it a safe early step.

## Before you change anything

Run `python3 <skill folder>/scripts/chain_coverage.py <traces file> .claude/hillclimb/<flow> baseline --exclude <router> --agent <name>`
for the subagent. Every chain it lists needs a baseline task that runs the
whole chain and grades its end, as step 1 describes. Then read the "Break map" in `PLAN.md`
for the breaks this kind of change can cause. If a chain or a break this change touches has
no task, stop and say so. A chain must have its task before you make the change. Whether to
go ahead with a gap in the break map is the person's call, as "No change without a task on
its chains" in `SKILL.md` says. A
change measured on an eval that cannot see its chains has not been measured.
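
The chain half of that check can be sketched in a few lines. This is not what
`chain_coverage.py` does inside, and `Task`, its fields and the agent names are
hypothetical. It assumes a chain is a run of consecutive agents in a task's route, and that
"grades its end" means the task checks the output of the chain's last agent.

```python
from dataclasses import dataclass

Chain = tuple[str, ...]


@dataclass(frozen=True)
class Task:
    """Hypothetical summary of one baseline task."""

    route: Chain  # agents the task ran, in order
    graded: frozenset[str]  # agents whose output the task checks


def covers(task: Task, chain: Chain) -> bool:
    """True if the task runs the whole chain and grades its last agent."""
    n = len(chain)
    # Assumption: the chain has to appear as consecutive steps of the route.
    runs_it = any(task.route[i:i + n] == chain for i in range(len(task.route) - n + 1))
    return runs_it and chain[-1] in task.graded


def uncovered(chains: list[Chain], tasks: list[Task]) -> list[Chain]:
    """Chains with no covering task. A non-empty list means stop and say so."""
    return [chain for chain in chains if not any(covers(task, chain) for task in tasks)]


# Hypothetical agents: the task runs both but grades only the first.
tasks = [Task(route=("diagnostics", "returns"), graded=frozenset({"diagnostics"}))]
print(uncovered([("diagnostics", "returns")], tasks))
```

Running every agent in the chain is not enough here: the chain above still counts as
uncovered, because nothing checks what its last agent produced.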

## Make the change

1. **Replace the handoff with a tool.** Name it for what it does (`diagnose_device`, not
   `call_diagnostics_agent`) and describe when to use it. Fill in `templates/tool_spec.md`
   for it first. "Returns" is the one exception to that template: this tool hands back
   the response shape of item 3, a conclusion with its evidence, not raw data. The tool
   runs the subagent in a fresh context with one brief and returns when the subagent is
   done. Do not use a real id as an example in the description or the schema, because the
   main agent can quote it to a user. Describe the format, or use an id that cannot exist.
2. **Edit the main agent's prompt and targets, and keep the edit small.** Take the
   subagent out of the list of agents the main agent can hand off to, and out of every
   rule that names it, so the tool is the only way to reach it in the variant you score.
   Add at most a sentence on when to call the tool. The description on the tool should do
   most of that work. This is the one part of the change every task shares, so list each
   line you touched in `change.md`. If no fold has happened yet, the main agent may still
   be a router that is told never to answer the user itself, and a required field can
   force it to ask the user for something. Allow exactly that, in one sentence, and say
   so in `change.md`.
3. **Give every such subagent the same response shape.** Use
   `templates/subagent_response.schema.json`: the conclusion, the data it was based on,
   the actions it took, and its confidence or caveats. Events for the UI travel on a
   separate channel, not in this object.
4. **Tell the subagent who it is talking to.** Say that it is called by another agent and
   never speaks to the user. The tool can add that text at call time, from one shared
   file. If the subagent's own prompt gives it a persona, greetings or a way of
   addressing the user, take those lines out, since they contradict that text and can end
   up inside the conclusion. Otherwise leave the prompt as its owner wrote it.
5. **Let the main agent check the conclusion** against data it can read cheaply, before it
   repeats the conclusion to the user. If the main agent has no data tools, it has only
   the evidence inside the result to go on. Leave it that way, since giving it a data tool
   is a second change, and list this check under what you skipped when you check in.
6. **Make the brief a set of required fields.** Whatever the subagent cannot work without
   (the serial number, the order id) is a required parameter of the tool, passed through as
   given. Free text is for the question only. A fact that lives in a free-text brief is a
   fact the main agent can leave out.
7. **Check the result in code.** The tool validates what the subagent returned against the
   schema before handing it to the main agent: every field present, the right types, no
   extras. An empty reply is an error. A reply that has content but does not fit the
   schema is passed on marked as low confidence, with a caveat that it was not checked.
   Do not pass a
   malformed or empty result along as if it were an answer.
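
A minimal sketch of items 1, 4, 6 and 7 in one wrapper. The name `diagnose_device`
comes from the list above. The parameter names and the response field names are the ones
the support-desk example uses, and `run_subagent` is a placeholder. The shared response
shape is in `templates/subagent_response.schema.json`. A plain key and type check stands
in for a schema validator.

```python
import json
from typing import Callable

# Use whatever your framework expects for a tool definition.
TOOL = {
    "name": "diagnose_device",
    "description": "Diagnose a device fault. Use when the user reports a faulty device.",
    "input_schema": {
        "type": "object",
        "properties": {
            # The format is described, and no real id appears as an example.
            "serial": {"type": "string", "description": "As printed on the label."},
            "question": {"type": "string", "description": "What to find out."},
        },
        "required": ["serial", "question"],
        "additionalProperties": False,
    },
}

# Field names as in the support-desk example, standing in for the shared response schema.
RESPONSE_FIELDS = {
    "conclusion": str,
    "evidence": list,
    "actions_taken": list,
    "confidence": str,
    "caveats": list,
}

# In practice this text would be read from the one shared file.
CALLED_BY_AGENT = "You are called by another agent and never speak to the user."


class ToolError(Exception):
    """The call was refused, or the subagent returned nothing."""


def fits_schema(result: object) -> bool:
    """Every field present, no extras, and the right top-level types."""
    return (
        isinstance(result, dict)
        and result.keys() == RESPONSE_FIELDS.keys()
        and all(isinstance(result[key], kind) for key, kind in RESPONSE_FIELDS.items())
    )


def check_result(raw: str) -> dict:
    """Return a valid result as is, flag one that does not fit, reject an empty one."""
    text = raw.strip()
    try:
        parsed = json.loads(text)
    except json.JSONDecodeError:
        parsed = text  # not JSON, but it may still say something
    if not parsed:  # covers "", "{}" and "null"
        raise ToolError("the subagent returned an empty reply")
    if fits_schema(parsed):
        return parsed
    return {
        "conclusion": text,
        "evidence": [],
        "actions_taken": [],
        "confidence": "low",
        "caveats": ["Did not fit the schema: not checked, and its actions are unknown."],
    }


def diagnose_device(args: dict, run_subagent: Callable[[str, str], str]) -> dict:
    """run_subagent is hypothetical: (added prompt text, brief) -> reply, fresh context."""
    required = TOOL["input_schema"]["required"]
    missing = [field for field in required if not args.get(field)]
    if missing:
        raise ToolError(f"missing required fields: {', '.join(missing)}")
    brief = json.dumps({field: args[field] for field in required})  # passed as given
    return check_result(run_subagent(CALLED_BY_AGENT, brief))
```

The flagged result says its actions are unknown, because an empty `actions_taken` list on its own
would read as "the subagent did nothing". Passing `run_subagent` in as an argument lets the
wrapper be tested with no model in the loop.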

For a `keep` row (full handoff), leave the subagent alone. Make sure that when control
comes back, the main agent is told what happened, so the rest of the conversation has that
context.
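
One possible shape for that note, assuming the code that returns control knows the outcome,
the actions taken and what is still open. `handback_note`, its parameters and the example
values are hypothetical, and how the text enters the main agent's context depends on the
framework.

```python
def handback_note(agent: str, outcome: str, actions: list[str], still_open: list[str]) -> str:
    """Hypothetical note for the main agent when a full handoff ends."""
    return "\n".join([
        f"Control is back from {agent}.",
        f"Outcome: {outcome}",
        # Write "none" so an empty list cannot be mistaken for a missing one.
        "Actions taken: " + ("; ".join(actions) or "none"),
        "Still open: " + ("; ".join(still_open) or "none"),
    ])


print(handback_note("billing", "card updated", ["replaced the saved card"], []))
```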

## Measure

1. Run the eval as the next variant and write `change.md` in the variant directory (first
   line: what changed).
2. Compare with the last variant that was kept:

   ```bash
   python3 <skill folder>/scripts/compare.py .claude/hillclimb/<flow> <last kept variant> <this variant>
   ```

3. **Read what went in and what came out.** For every task that calls the tool, open the
   trace even if it passed. Going in: did the call carry every fact the subagent needed?
   Coming out: did the conclusion, with its caveats, reach the reply to the user unchanged?
   Count the caveats in the result and in the reply. The call and the result are the two
   handoffs this change adds, and a wording check can pass while one of them drops
   something.
4. **Test the two failure paths directly,** with no model in the loop: a call with a
   required field missing is refused, and a result that does not fit the schema comes back
   flagged. Keep both as unit tests.
5. **Read the neighbours' tasks, not only this subagent's.** Tasks that chain it with
   others (it runs, then another agent uses what it found) are where a structured result
   either helps or loses detail the old free-text summary carried. Then look at tasks that
   never used this subagent: the main agent has a new tool and an edited prompt. It should
   not start calling the tool where it did not delegate before, and "Paths that changed"
   in the comparison shows whether any of them now takes a different route. Look at the
   main agent's input tokens per call too: a longer prompt and one more tool definition
   are paid on every call of every task.
6. **Prove any rule you moved.** Usually none moves here, since the subagent keeps its
   prompt and its tools. If the wrapper tool took on a hard limit (a required approval, a
   cap on what the subagent may change), call the tool directly with a case that must be
   refused, and keep that as a unit test.
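
The tests in items 4 and 6 might look like this. `review_refund`, its fields and the cap are
hypothetical, a small stand-in so the example runs alone. Import the real wrapper tool in
its place. A mock replaces the subagent, which keeps the model out of the loop.

```python
import json
import unittest
from unittest.mock import Mock

REFUND_CAP = 100  # hypothetical hard limit the wrapper took on


class ToolError(Exception):
    """The wrapper refused the call."""


def review_refund(args: dict, run_subagent) -> dict:
    """Hypothetical stand-in for the wrapper tool, with a shortened response shape."""
    if "order_id" not in args or "amount" not in args:
        raise ToolError("missing a required field")
    if args["amount"] > REFUND_CAP:
        raise ToolError("over the cap")
    raw = run_subagent(json.dumps(args))
    try:
        result = json.loads(raw)
    except json.JSONDecodeError:
        result = None
    if isinstance(result, dict) and set(result) == {"conclusion", "confidence", "caveats"}:
        return result
    return {"conclusion": raw, "confidence": "low", "caveats": ["not checked"]}


class FailurePaths(unittest.TestCase):
    def assert_refused(self, args: dict) -> None:
        subagent = Mock()
        with self.assertRaises(ToolError):
            review_refund(args, subagent)
        subagent.assert_not_called()  # refused before any model work starts

    def test_missing_field_is_refused(self):
        self.assert_refused({"amount": 10})

    def test_amount_over_cap_is_refused(self):
        self.assert_refused({"order_id": "no-such-order", "amount": REFUND_CAP + 1})

    def test_result_that_does_not_fit_is_flagged(self):
        subagent = Mock(return_value="Looks fine to refund.")
        result = review_refund({"order_id": "no-such-order", "amount": 10}, subagent)
        self.assertEqual(result["confidence"], "low")
        self.assertTrue(result["caveats"])
```

Run the file with `python3 -m unittest <test file>`. Asserting that the subagent was never
called shows that the limit lives in the wrapper and not in the subagent's prompt.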

## Decide

This section is what you recommend at the check-in. The person makes the call.

- **Holds:** recommend keeping it. Once the person agrees, delete what only the old
  handoff used. Leave anything the new tool or another subagent still runs on.
- **Unclear:** worse by a single rep on a task that never calls the tool, with no cause in
  the trace. Recommend more reps, as "When a result is unclear" in `SKILL.md` describes.
- **Worse:** read the traces first. The usual causes are a tool description that does not
  say when to call it, a required fact left out of the call, or a result the main agent
  repeats without its caveats. Recommend the fix, and if the person agrees, make it and
  rerun as the next variant.
- **Still worse after a fix:** recommend reverting to the handoff and note in `PLAN.md`
  what it lost on.
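
The four cases can be read as one ordered rule, sketched here with hypothetical names. It
assumes the traces have already been read and that "holds" means no task got worse.
"Unclear" covers each task that is worse by a single rep, never calls the tool and shows no
cause in its trace. It only produces a recommendation.

```python
from dataclasses import dataclass


@dataclass(frozen=True)
class Regression:
    """Hypothetical record of one task that scored worse than the last kept variant."""

    reps_lost: int
    calls_tool: bool
    cause_in_trace: bool


def recommend(regressions: list[Regression], fix_tried: bool) -> str:
    """What to recommend at the check-in. The person still makes the call."""
    if not regressions:
        return "keep"
    # Every regression matches every part of the "Unclear" case.
    unclear = Regression(reps_lost=1, calls_tool=False, cause_in_trace=False)
    if all(regression == unclear for regression in regressions):
        return "more reps"
    return "revert" if fix_tried else "fix"
```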

## What this does not fix

Write these in `PLAN.md` so they are revisited, for example at the next model upgrade:

- The subagent still has its own prompt, its own owner and its own evals.
- Each call still hands back a summary, and summaries lose detail.
- Each call is a nested model loop, which adds latency.
- The structured result is usually larger than the summary it replaces, and the main agent
  reads all of it.
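
A rough way to size the last cost, together with the longer prompt and the added tool
definition. It assumes each result stays in the main agent's context for every later call,
with no trimming. The function and all the numbers are made up for illustration, so use the
token counts from your own traces.

```python
def extra_input_tokens(
    main_calls: int,
    prompt_growth: int,
    tool_definition: int,
    results: list[tuple[int, int, int]],
) -> int:
    """Hypothetical estimate of the main agent's added input tokens for one task.

    Each entry in results is (result tokens, old summary tokens, later calls that read it).
    """
    on_every_call = main_calls * (prompt_growth + tool_definition)
    on_later_calls = sum((result - summary) * reads for result, summary, reads in results)
    return on_every_call + on_later_calls


# Made-up numbers: 6 * (40 + 180) + (600 - 150) * 3
print(extra_input_tokens(6, 40, 180, [(600, 150, 3)]))  # prints 2670
```

A task that never calls the tool has an empty `results` list and still pays the first term.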

## Check in

Use the layout in `SKILL.md`.

- **Found:** the comparison table, every task that changed with its cause from the trace,
  any task whose route changed, what you edited in the main agent's prompt, and anything
  you skipped.
- **Recommend:** keep, fix or revert, or more reps when the result is unclear, with the
  reason. Then the next item on the worklist with its token estimate from the baseline
  (`estimate.py`, shown next to what this run used).
- **Need:** one question, "Keep it and go on to <next item>? keep and go on / keep and
  stop / fix / revert".

The person decides. Then tick the item in `PLAN.md` with the numbers and their decision.
