# Step 5: Upkeep

A single agent that many teams add to needs a few habits to stay good. Run through this
step after the first fold, again when the plan is finished, and whenever the model changes.

## Shrink the system prompt

The rules and descriptions that named a folded subagent were removed in its fold and
scored with it. What is left for this step is what no single fold owned: ordering rules
between agents that are gone, rules that contradict each other, and lines written for an
older model. Remove those first. Then run `/claude-api prompt-audit` on the system prompt,
the skills and the tool descriptions. It flags instructions written for older models and
proposes a diff. Each team can run it on its own skills too.
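
Ordering rules between removed agents can often be found by name. A minimal sketch,
assuming you have the prompt as text and a list of the agents already folded. The function,
the agent names and the sample prompt are all hypothetical.

```python
import re


def leftover_lines(prompt: str, removed_agents: list[str]) -> list[tuple[int, str]]:
    """Return (line number, line) for each prompt line that names a removed agent."""
    if not removed_agents:
        return []
    # Match whole names only, ignoring case; escape names so "." or "-" stay literal.
    names = "|".join(re.escape(name) for name in removed_agents)
    pattern = re.compile(rf"\b(?:{names})\b", re.IGNORECASE)
    return [
        (number, line)
        for number, line in enumerate(prompt.splitlines(), start=1)
        if pattern.search(line)
    ]


# Hypothetical prompt and agent names, for illustration only.
PROMPT = """Answer in the customer's language.
Call triage-agent before billing-agent.
Never share card numbers."""

print(leftover_lines(PROMPT, ["triage-agent", "billing-agent"]))
# [(2, 'Call triage-agent before billing-agent.')]
```

A name search finds only rules that name an agent. Contradictions and lines written for an
older model still need a careful read.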

Delete by default. When behaviour is off, the fix is rarely one more sentence in the
system prompt. It is usually a clearer skill or a better tool result.

Anything in this step that edits the system prompt, removes a skill or rewrites a tool
description changes what every task sees. Gather each round of these edits into one
change: give it its own variant and compare it with the last kept variant. Check in with
the size of the run before it starts, and with keep, fix or revert once it is done.
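
One way to summarise that comparison for the check-in, sketched under the assumption that
both variants ran the same tasks and each task is a plain pass or fail. The function, the
task names and the rule that picks keep, fix or revert are hypothetical; use your own bar.

```python
def compare(kept: dict[str, bool], variant: dict[str, bool]) -> dict:
    """Compare a new variant with the last kept one, task by task."""
    if kept.keys() != variant.keys():
        raise ValueError("both variants must run the same tasks")
    fixed = sorted(task for task in kept if variant[task] and not kept[task])
    broke = sorted(task for task in kept if kept[task] and not variant[task])
    # Hypothetical rule: no regressions -> keep; gains at least match
    # the regressions -> fix; otherwise -> revert.
    if not broke:
        suggestion = "keep"
    elif len(fixed) >= len(broke):
        suggestion = "fix"
    else:
        suggestion = "revert"
    return {"fixed": fixed, "broke": broke, "suggestion": suggestion}


# Hypothetical results for three tasks.
kept_run = {"refund": True, "address": True, "upgrade": False}
variant_run = {"refund": True, "address": False, "upgrade": True}

print(compare(kept_run, variant_run))
# {'fixed': ['upgrade'], 'broke': ['address'], 'suggestion': 'fix'}
```

Both runs here pass two tasks out of three, so a total alone would hide the regression.
Listing tasks by name shows it. The suggestion is an input to the check-in, not the decision.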

## Keep the skill library healthy

- `/skill-doctor` shows what each skill costs in context and how often it is used. Remove
  the ones nobody loads.
- `/skill-creator` drafts new skills and audits existing ones for descriptions that are
  vague or overlap.
- For each skill, keep the with-and-without test from step 3. Rerun it at every model
  upgrade and retire the skills the model no longer needs.
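
The two removal rules in this list can be combined into one check. A minimal sketch,
assuming you copy each skill's load count and its with-and-without results into a record by
hand. The record, the skill names, the numbers and the `min_gain` threshold are
hypothetical, and none of this reflects the output format of `/skill-doctor`.

```python
from dataclasses import dataclass
from typing import Optional


@dataclass(frozen=True)
class SkillStats:
    """Hypothetical record for one skill."""

    name: str
    loads: int  # how often the skill was loaded
    passed_with: int  # eval tasks passed with the skill
    passed_without: int  # the same tasks passed without it


def retirement_reason(stats: SkillStats, min_gain: int = 1) -> Optional[str]:
    """Return why a skill should be retired, or None if it earns its place."""
    if stats.loads == 0:
        return "never loaded"
    # Hypothetical bar: the skill must win at least min_gain extra tasks.
    if stats.passed_with - stats.passed_without < min_gain:
        return "no longer needed"
    return None


# Hypothetical numbers, for illustration only.
skills = [
    SkillStats("refunds", loads=40, passed_with=18, passed_without=11),
    SkillStats("date-formats", loads=25, passed_with=20, passed_without=20),
    SkillStats("legacy-export", loads=0, passed_with=15, passed_without=9),
]

for skill in skills:
    print(skill.name, retirement_reason(skill))
# refunds None
# date-formats no longer needed
# legacy-export never loaded
```

On a small or noisy eval, raise `min_gain` or repeat the run before trusting a gap of one
task.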

## Tune, then trim cost

- `/claude-api hillclimb` iterates on a skill or tool description against the eval. Give
  it one target at a time.
- `/claude-api cost-optimize` profiles where the tokens go and proposes savings one change
  at a time. Run it once the design has stopped moving.
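
To see why one target and one change at a time matters, here is a generic greedy loop: try
an edit, score it, keep it only if the score rises. It is a sketch of the idea, not how
either command works inside. The function, the edits and the keyword score standing in for
the eval are hypothetical.

```python
from typing import Callable

Edit = tuple[str, Callable[[str], str]]


def tune_one_target(
    text: str, edits: list[Edit], score: Callable[[str], int]
) -> tuple[str, list[str]]:
    """Apply edits one at a time, keeping each only if it raises the score."""
    best = score(text)
    kept = []
    for name, edit in edits:
        candidate = edit(text)
        candidate_score = score(candidate)
        # Only one thing changed, so the difference belongs to this edit.
        if candidate_score > best:
            text, best = candidate, candidate_score
            kept.append(name)
    return text, kept


def toy_score(description: str) -> int:
    """Hypothetical stand-in for an eval run: count lowercase keywords."""
    return sum(word in description for word in ("refund", "invoice"))


# Hypothetical edits to one skill description.
edits = [
    ("mention refunds", lambda t: t + " Use for refunds."),
    ("capitalise everything", str.upper),
    ("mention invoices", lambda t: t + " Use for invoices."),
]

final, kept = tune_one_target("Handles billing.", edits, toy_score)
print(kept)
# ['mention refunds', 'mention invoices']
```

Had all three edits gone in together, a single score could not have told you which one
helped and which one hurt.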

## Settle who owns what

Copy `templates/CONTRIBUTING-skills.md` into the repo and adapt it. The short version:

- One small central team owns the system prompt, the shared end-to-end eval, and the
  review of anything new.
- Each domain team owns its skills and tools, names a person responsible for them, and
  ships an eval with each skill.
- Nothing new ships without a run of the shared eval.
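
The rule that every skill has a named person and an eval is easy to check automatically. A
minimal sketch, assuming a hypothetical layout where each skill folder holds an `OWNER`
file and an `evals/` folder. Match the names to whatever your adapted contributing file
says.

```python
import tempfile
from pathlib import Path


def missing_pieces(skills_dir: Path) -> dict[str, list[str]]:
    """Map each skill folder to what it lacks: an owner, an eval, or both."""
    problems = {}
    for skill in sorted(p for p in skills_dir.iterdir() if p.is_dir()):
        missing = []
        owner = skill / "OWNER"  # hypothetical file name
        if not owner.is_file() or not owner.read_text().strip():
            missing.append("owner")
        evals = skill / "evals"  # hypothetical folder name
        if not evals.is_dir() or not any(evals.iterdir()):
            missing.append("eval")
        if missing:
            problems[skill.name] = missing
    return problems


# Build a throwaway example: one complete skill and one empty one.
with tempfile.TemporaryDirectory() as tmp:
    root = Path(tmp)
    (root / "refunds" / "evals").mkdir(parents=True)
    (root / "refunds" / "evals" / "basic.json").write_text("[]")
    (root / "refunds" / "OWNER").write_text("example-owner\n")
    (root / "returns").mkdir()
    report = missing_pieces(root)

print(report)
# {'returns': ['owner', 'eval']}
```

This only confirms the files exist. It does not replace the central review or the run of
the shared eval.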

## Check in

Check in with what was deleted, what the audit proposed, the comparison for the round, and
the ownership file. The plan is finished when every row is ticked or has a written reason
for staying as it is.
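
That finish condition can be partly checked mechanically. A minimal sketch over the plan's
Worklist, whose rows are checkboxes. The function and the sample rows are hypothetical;
adjust the pattern to your plan file.

```python
import re

# Checkbox rows: "- [x] text" or "- [ ] text".
ROW = re.compile(r"^- \[([ xX])\] (.+)$")


def open_rows(plan: str) -> list[str]:
    """Return rows that are not ticked."""
    rows = []
    for line in plan.splitlines():
        match = ROW.match(line.strip())
        if match and match.group(1) == " ":
            rows.append(match.group(2))
    return rows


# Hypothetical plan rows.
PLAN = """- [x] fold triage-agent
- [ ] fold billing-agent
- [ ] fold search-agent"""

print(open_rows(PLAN))
# ['fold billing-agent', 'fold search-agent']
```

An empty list means every row is ticked. Each row it lists needs a written reason for
staying as it is. Whether each reason holds up is still a question for the check-in.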
